# Deploy Claude for Microsoft 365 in Claude for Government
Source: https://claude.com/docs/government/deploy-microsoft-365/configure

Download the Claude for Microsoft 365 manifest from your Claude for Government host and deploy the add-in to users from the Microsoft 365 admin center.

> **Who this is for:** Microsoft 365 administrators who make the Claude for Microsoft 365 add-in available to agency users in Excel, Word, and PowerPoint.

In Claude for Government, Claude for Microsoft 365 is in early access. To request access for your agency, contact your Anthropic representative.

Claude for Microsoft 365 is an Office add-in that opens Claude in a pane beside the workbook, document, or presentation a user is editing. In Claude for Government, Office loads the add-in from your Claude for Government host, and the add-in sends its sign-in and chat traffic to that host. The host is written into the add-in's manifest, a small XML file that tells Office where to load the add-in from. You make the add-in available from the Microsoft 365 admin center by uploading the manifest and assigning it to users. Microsoft 365 Government tenants can't use the public add-in store, so you deploy the manifest yourself (see Microsoft's [guidance for Office Add-ins on government clouds](https://learn.microsoft.com/en-us/office/dev/add-ins/publish/government-cloud-guidance)).

The [Microsoft 365 connector](/docs/government/connectors/microsoft-365), which lets Claude Desktop read your agency's Outlook, OneDrive, SharePoint, and Teams content, is a separate feature with its own setup.

## Before you begin

Confirm each of the following before you deploy the manifest. Your agency's Claude for Government administrators handle the first two.

* **Claude for Microsoft 365 is turned on.** Check that the **Claude for Microsoft 365** switch under [Product availability](/docs/government/config/settings#product-availability) is on, either for everyone or for [one group](/docs/government/config/overview#turn-a-feature-on-for-one-group). It is off by default. While it is off, users who sign in from the add-in are told that Claude for Microsoft 365 is not turned on for their organization.
* **User accounts exist.** The add-in signs users in to their Claude for Government accounts. Each user needs a [routing rule](/docs/government/tenant-admin/identity-and-access) that covers them and a [seat tier](/docs/government/org-admin/seat-tiers) with at least one model enabled.
* **Office is a supported version.** The add-in needs the Office builds listed under supported versions for [Excel](/docs/office-agents/excel#supported-versions), [Word](/docs/office-agents/word#supported-versions), and [PowerPoint](/docs/office-agents/powerpoint#supported-versions).
* **Devices can reach your Claude for Government host.** Office on every device must reach your Claude for Government host over HTTPS (port 443).
* **Devices can reach Microsoft's Office add-in library.** At startup the pane loads Microsoft's `office.js` library from one of these Microsoft hosts, chosen by the `?officecdn=` parameter you add when you [download the manifest](#download-the-manifest):
  * no `?officecdn=` parameter: `appsforoffice.microsoft.com`
  * `?officecdn=gcc`: `appsforoffice.gcc.cdn.office.net`
  * `?officecdn=gcch`: `appsforoffice.gcch.cdn.office.net`
  * `?officecdn=dod`: `appsforoffice.dod.cdn.office.net`
* **Your telemetry collector accepts the add-in's requests.** When a [**Telemetry endpoint**](/docs/government/config/settings#telemetry-endpoint) is set, the pane on each device sends its telemetry directly to that collector. The collector must be reachable from users' networks and must accept cross-origin requests from your Claude for Government host, which is the add-in's origin.
* **Your connectors accept the add-in's requests.** The pane on each device connects directly to every connector that applies to Claude for Microsoft 365 (see the [**Connectors** card](/docs/government/config/settings#tool-and-connector-cards)). Each connector must be reachable from users' networks and must accept cross-origin requests from your Claude for Government host, which is the add-in's origin.
* **Browsers can reach sign-in.** Sign-in happens in the user's default web browser, not in the pane. Browsers on each device must reach your Claude for Government host, the Claude for Government sign-in service (a separate host that your Anthropic representative provides), and your agency's identity provider. These are the same hosts [Claude Desktop sign-in](/docs/government/deploy-desktop/configure#before-you-begin) needs.
* **You can deploy add-ins in the Microsoft 365 admin center.** You need an admin center account that can deploy add-ins, and users need the Microsoft 365 Apps versions and Exchange Online mailboxes listed in Microsoft's [requirements for Centralized Deployment](https://learn.microsoft.com/en-us/microsoft-365/admin/manage/centralized-deployment-of-add-ins).
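
The network items in this list can be spot-checked from a representative device. The following is a minimal sketch, not a supported tool: it tests whether a host completes a TLS handshake on port 443, and whether a connector answers a CORS preflight from the add-in's origin. The function names are hypothetical. The add-in sends `POST` requests to every connector with at least the `content-type` and `mcp-protocol-version` headers.

```python
import socket
import ssl
import urllib.request

# office.js host for each ?officecdn= value (None means no parameter).
OFFICE_JS_HOSTS = {
    None: "appsforoffice.microsoft.com",
    "gcc": "appsforoffice.gcc.cdn.office.net",
    "gcch": "appsforoffice.gcch.cdn.office.net",
    "dod": "appsforoffice.dod.cdn.office.net",
}

# Add any other header that applies to the connector you test.
CONNECTOR_HEADERS = ("content-type", "mcp-protocol-version")


def tls_reachable(host: str, timeout: float = 5.0) -> bool:
    """Hypothetical helper: True if a verified TLS handshake on port 443 succeeds."""
    context = ssl.create_default_context()
    try:
        with socket.create_connection((host, 443), timeout=timeout) as sock:
            with context.wrap_socket(sock, server_hostname=host):
                return True
    except OSError:  # DNS, timeout, connection, and certificate errors
        return False


def preflight_allows(status: int, headers, origin: str, request_headers) -> bool:
    """Hypothetical helper: judge a preflight response."""
    if not 200 <= status < 300:
        return False
    if headers.get("Access-Control-Allow-Origin") not in (origin, "*"):
        return False
    listed = headers.get("Access-Control-Allow-Headers", "")
    allowed = {name.strip().lower() for name in listed.split(",")}
    # The reply must cover every header name that was sent.
    return all(
        name in allowed or ("*" in allowed and name != "authorization")
        for name in request_headers
    )


def accepts_cross_origin(url: str, origin: str, request_headers, timeout: float = 5.0) -> bool:
    """Hypothetical helper: send an OPTIONS preflight to url and judge the reply."""
    request = urllib.request.Request(
        url,
        method="OPTIONS",
        headers={
            "Origin": origin,
            "Access-Control-Request-Method": "POST",
            "Access-Control-Request-Headers": ",".join(request_headers),
        },
    )
    try:
        with urllib.request.urlopen(request, timeout=timeout) as response:
            return preflight_allows(response.status, response.headers, origin, request_headers)
    except OSError:  # network failures and error status codes
        return False
```

For example, call `tls_reachable(OFFICE_JS_HOSTS["gcch"])` for a GCC High tenant, or `accepts_cross_origin("https://connector.agency.example/mcp", "https://claude.agency.example", CONNECTOR_HEADERS)`, where both `.example` hosts are placeholders for your own. `tls_reachable` opens a direct connection, so on a network that requires a proxy it can fail even though Office succeeds.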

## Download the manifest

Your Claude for Government host serves the manifest at the fixed path `/office/manifest-fedstart.xml`. If you are unsure of your host, ask your Anthropic representative.

```text
https://<claude-for-government-host>/office/manifest-fedstart.xml
```

If your tenant is in GCC High, add `?officecdn=gcch` to the end of the address. If it is in DoD, add `?officecdn=dod`. In GCC, adding `?officecdn=gcc` is optional. Choose the parameter before your first deployment. To change it later, remove the add-in in the admin center, download the file again with the new parameter, and deploy the new file.
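
Because changing the parameter means redeploying, it can help to build the address once and reuse it. This minimal sketch combines the fixed path with an optional `officecdn` value and rejects values this page doesn't list. The function name `manifest_url` and the host `claude.agency.example` are hypothetical.

```python
from typing import Optional
from urllib.parse import urlencode, urlunsplit

MANIFEST_PATH = "/office/manifest-fedstart.xml"
OFFICECDN_VALUES = {"gcc", "gcch", "dod"}


def manifest_url(host: str, officecdn: Optional[str] = None) -> str:
    """Hypothetical helper: build the manifest download address."""
    if officecdn is not None and officecdn not in OFFICECDN_VALUES:
        raise ValueError(f"unknown officecdn value: {officecdn!r}")
    # With no value, the query string is left off entirely.
    query = urlencode({"officecdn": officecdn}) if officecdn else ""
    return urlunsplit(("https", host, MANIFEST_PATH, query, ""))


# claude.agency.example is a placeholder for your Claude for Government host.
print(manifest_url("claude.agency.example", "gcch"))
# https://claude.agency.example/office/manifest-fedstart.xml?officecdn=gcch
```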

Open the address in a browser and save the file. In the saved file, check that the `SourceLocation` line names your Claude for Government host. If it doesn't, contact your Anthropic representative. If your host answers to more than one name, pick one name and always download from it. The add-in's identity follows the host name in the address, so files downloaded under two names install as two separate add-ins.
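
The `SourceLocation` check can also be scripted. This minimal sketch assumes the file follows Microsoft's XML add-in manifest format, where `SourceLocation` carries its address in a `DefaultValue` attribute. The function names, the sample XML, and the host `claude.agency.example` are hypothetical and aren't taken from the real manifest.

```python
import xml.etree.ElementTree as ET
from urllib.parse import urlsplit


def source_location_hosts(manifest: bytes) -> set:
    """Hypothetical helper: collect host names from SourceLocation elements."""
    hosts = set()
    for element in ET.fromstring(manifest).iter():
        # Drop the "{namespace}" prefix so any schema version matches.
        if element.tag.rsplit("}", 1)[-1] != "SourceLocation":
            continue
        # Assumption: the address is in DefaultValue; elements without it are skipped.
        url = element.get("DefaultValue")
        if url:
            hosts.add(urlsplit(url).hostname)
    return hosts


def names_expected_host(manifest: bytes, expected_host: str) -> bool:
    """Hypothetical helper: True only if the expected host is the sole host found."""
    return source_location_hosts(manifest) == {expected_host.lower()}


# Hypothetical fragment, not the contents of manifest-fedstart.xml.
SAMPLE = b"""<OfficeApp xmlns="http://schemas.microsoft.com/office/appforoffice/1.1">
  <DefaultSettings>
    <SourceLocation DefaultValue="https://claude.agency.example/pane"/>
  </DefaultSettings>
</OfficeApp>"""

print(names_expected_host(SAMPLE, "claude.agency.example"))  # True
```

To check the file you saved, pass `pathlib.Path("manifest-fedstart.xml").read_bytes()` in place of `SAMPLE`. Comparing against the one host name you chose also flags a file that names a different alias of your host.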

The manifest installs Claude in Excel, Word, and PowerPoint and asks Office for permission to read and change the open document, which is how Claude edits the file a user is working in. The admin center and Office list the add-in as **Claude for Government**, and the ribbon button is labeled **Claude**.
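
To review what the file requests before you upload it, you can read the name, applications, and permission from it. This minimal sketch assumes Microsoft's XML add-in manifest format, in which Excel, Word, and PowerPoint appear as the hosts `Workbook`, `Document`, and `Presentation`, and read and write access appears as `ReadWriteDocument`. The function name and the sample XML are hypothetical, and the real manifest may differ. It needs Python 3.8 or later for the `{*}` namespace wildcard.

```python
import xml.etree.ElementTree as ET


def summarize_manifest(manifest: bytes) -> dict:
    """Hypothetical helper: report display name, Office hosts, and permission."""
    root = ET.fromstring(manifest)
    # Assumption: these elements sit directly under the root, as in Microsoft's format.
    name = root.find("{*}DisplayName")
    hosts = root.findall("{*}Hosts/{*}Host")
    return {
        "display_name": name.get("DefaultValue") if name is not None else None,
        "hosts": [host.get("Name") for host in hosts],
        "permissions": root.findtext("{*}Permissions"),
    }


# Hypothetical fragment, not the contents of manifest-fedstart.xml.
SAMPLE = b"""<OfficeApp xmlns="http://schemas.microsoft.com/office/appforoffice/1.1">
  <DisplayName DefaultValue="Claude for Government"/>
  <Hosts>
    <Host Name="Workbook"/>
    <Host Name="Document"/>
    <Host Name="Presentation"/>
  </Hosts>
  <Permissions>ReadWriteDocument</Permissions>
</OfficeApp>"""

for key, value in summarize_manifest(SAMPLE).items():
    print(f"{key}: {value}")
```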

## Deploy from the Microsoft 365 admin center

Microsoft doesn't offer its **Integrated apps** page in its [government clouds](https://learn.microsoft.com/en-us/microsoft-365/admin/manage/test-and-deploy-microsoft-365-apps), so GCC, GCC High, and DoD tenants deploy from **Settings > Add-ins** (Microsoft's [Centralized Deployment](https://learn.microsoft.com/en-us/microsoft-365/admin/manage/centralized-deployment-of-add-ins)). If your admin center shows **Integrated apps** instead, select **Settings > Integrated apps**, select **Upload custom apps**, and choose **Office Add-in** as the app type. In either case, upload the file you saved rather than entering its web address, so that Microsoft's service doesn't have to reach your Claude for Government host.

### Deploy from the Add-ins page

1. Sign in to the Microsoft 365 admin center for your cloud with an account that can deploy add-ins.
2. In the left pane, select **Show all**, then select **Settings > Add-ins**.
3. Select **Deploy Add-in**, then select **Next**.
4. Under **Deploy a custom add-in**, select **Upload custom apps**.
5. Choose the option to upload a manifest file from your device, browse to the `manifest-fedstart.xml` file you saved, and select **Upload**.
6. On the **Configure add-in** page, choose who gets the add-in: **Everyone**, **Specific users/groups**, or **Just me**. Deploying to yourself or a small group first lets you confirm the add-in works on a representative device before a wider rollout.
7. Select **Deploy**.

A deployment can take up to 24 hours to reach every assigned user, and users may need to restart the Office application before the add-in appears. To change who has the add-in or to remove it later, see Microsoft's [Manage add-ins in the Microsoft 365 admin center](https://learn.microsoft.com/en-us/microsoft-365/admin/manage/manage-addins-in-the-admin-center).

## What users see

Once the deployment reaches a user, a **Claude** button appears on the **Home** tab of the ribbon in Excel, Word, and PowerPoint. The add-in is also listed under **Admin Managed** in Office's add-ins window. Selecting the button opens the Claude pane, which shows a **Log in** button.

When the user selects **Log in**, the pane shows a short code and opens the Claude for Government sign-in page in the user's default browser. If the browser doesn't open, the user selects **Continue in browser** under the code. The code is valid for 10 minutes, after which the pane offers **Start over**. In the browser, the user:

1. Enters their agency email address.
2. Signs in through your agency's identity provider.
3. Acknowledges the U.S. Government system-use notification.
4. Checks that the code shown matches the one in the pane, then selects **Approve**.

When the user returns to the pane, it shows **You're signed in**, and selecting **Continue** opens Claude. On a user's first sign-in, the pane shows a short welcome and a notice to acknowledge before the chat box appears. For what users can do once signed in, see the Claude for Microsoft 365 guides for [Excel](/docs/office-agents/excel), [Word](/docs/office-agents/word), and [PowerPoint](/docs/office-agents/powerpoint). For the settings that apply to the add-in, see [Available settings](/docs/government/config/settings).
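
The sign-in steps above can be sketched as a small state model that shows what the pane displays at each point. It illustrates the visible behavior only and is not the add-in's implementation. The class, its methods, the code format, and treating the code as expired at exactly 10 minutes are assumptions.

```python
from dataclasses import dataclass
from datetime import datetime, timedelta, timezone

CODE_LIFETIME = timedelta(minutes=10)


@dataclass
class SignInAttempt:
    """Hypothetical model of one selection of Log in."""

    pane_code: str
    issued_at: datetime
    approved: bool = False

    def expired(self, now: datetime) -> bool:
        # Assumption: the code counts as expired at exactly 10 minutes.
        return now - self.issued_at >= CODE_LIFETIME

    def approve(self, browser_code: str, now: datetime) -> bool:
        # Stands in for the user comparing the two codes, then selecting Approve.
        if browser_code == self.pane_code and not self.expired(now):
            self.approved = True
        return self.approved

    def pane_shows(self, now: datetime) -> str:
        if self.approved:
            return "You're signed in"
        if self.expired(now):
            return "Start over"
        return self.pane_code


start = datetime(2025, 1, 1, 9, 0, tzinfo=timezone.utc)  # arbitrary example time
attempt = SignInAttempt("ABCD-1234", start)  # hypothetical code format
print(attempt.pane_shows(start + timedelta(minutes=11)))  # Start over
attempt.approve("ABCD-1234", start + timedelta(minutes=3))
print(attempt.pane_shows(start + timedelta(minutes=4)))  # You're signed in
```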

To confirm the deployment, sign in as a user you assigned the add-in to, ask Claude a question about the open file, and check that it answers.